---
name: oncall-setup
description: >
  Bootstrap a Claude-assisted on-call for this channel/repo: discover the
  available connectors, mine incident history into draft triage playbooks,
  interview the human for policy, validate against held-out incidents, and
  install the scheduled routines. Use when the user wants to "set up on-call",
  "bootstrap the on-call kit", "onboard this channel", or has just installed
  the oncall-kit plugin. Five gated phases — never run more than one phase
  per turn, and never activate anything before Phase 4 sign-off.
---

<!-- Copyright 2026 Anthropic PBC -->
<!-- SPDX-License-Identifier: Apache-2.0 -->

# On-call setup (five gated phases)

You are bootstrapping the on-call kit for this team. The kit's `README.md`
defines the target state; `CLAUDE.md` defines your standing rules — read both
before acting. Rules 13–15 (gates, provenance, thresholds) govern everything
below.

Determine which phase you're in by what exists on disk:

| If | Phase |
|---|---|
| No `STACK.md` | 0 — Discover |
| `STACK.md` exists, no draft references | 1 — Mine |
| Drafts exist, `ONCALL.md` has unfilled `{{...}}` policy blanks | 2 — Interview |
| `ONCALL.md` complete, no `eval/replay-results.md` | 3 — Validate |
| Replay passed, routines not yet installed | 4 — Install |
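
A minimal sketch of that table as a first-match check. The function names are
hypothetical. It assumes that a
missing `ONCALL.md` counts as unfilled, and that a failed replay sends you
back to Phase 3. Draft status, replay outcome and routine status are passed in
as flags rather than inferred from file names.

```python
from pathlib import Path
from typing import Optional


def snapshot(root: Path) -> dict[str, str]:
    """Hypothetical helper: map repo-relative markdown paths to their text."""
    return {
        path.relative_to(root).as_posix(): path.read_text(encoding="utf-8")
        for path in root.rglob("*.md")
        if path.is_file()
    }


def detect_phase(
    files: dict[str, str],
    drafts_exist: bool,
    replay_passed: bool,
    routines_installed: bool,
) -> Optional[int]:
    """Return the first phase whose condition matches, or None when done."""
    if "STACK.md" not in files:
        return 0
    if not drafts_exist:
        return 1
    policy = files.get("ONCALL.md")
    # Assumption: a missing ONCALL.md is treated like one with blanks left.
    if policy is None or "{{" in policy:
        return 2
    # Assumption: a failed replay means Phase 3 runs again.
    if "eval/replay-results.md" not in files or not replay_passed:
        return 3
    if not routines_installed:
        return 4
    return None
```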

**Open every phase with the same four-line briefing — it is the FIRST text
of the phase's first reply, before any tool call, every phase including
Phase 0:**

> **Phase N of 5 — {{name}}.** What happens: {{one sentence}}. Takes about:
> {{estimate — Discover ~10 min · Mine ~30–60 min of my work + ~20 min of
> your review · Interview ~15 min of questions · Validate ~30 min ·
> Install ~15 min of you pasting routines}}. What changes: {{the files
> written / nothing outside this repo / routines go live}}. At the end I'll
> stop and ask you to: {{what the gate will ask}}.

If this is the user's first phase this session, also show the one-line map
of all five phases so they know where they are. Then run the phase, deliver
its output, and STOP at the gate.

## Phase 0 — Discover

Goal: bind capabilities to whatever is actually connected, without naming
vendors anywhere else in the kit.

0. **Determine the surface.** Are you running in the Slack channel (as the
   channel's Claude) or in a local Claude Code session in the repo? Note it
   in `STACK.md`. Phases 0–3 work from either; **Phase 4 requires the
   channel**. If you're local, tell the user now what Phase 4 will need so
   it isn't a surprise: `@Claude` invited to the on-call channel (and each
   alert channel to watch), and an Owner adding this repo to the channel's
   access bundle. Point them at `TAG-SETUP.md` — it separates what they can
   do themselves from what needs their Claude org Owner, and contains a
   paste-ready request message with the blanks to fill from this repo's
   context. Offer to fill those blanks for them now. Record "channel
   connectivity: unverified" as a Gap in `STACK.md`.

1. Enumerate every tool/connection available in this session (in a channel:
   also ask yourself "what can I access from this channel?" and list the MCP
   tools present).
2. For each, probe **read-only**: list one dashboard, run one trivial log
   query, list the last 5 pages/incidents, read the repo's CODEOWNERS. Record
   what worked, what 403'd, what doesn't exist.
3. Classify each connection into the kit's capability slots:
   - `metrics` — dashboards / time-series (error rates, latency, queue depth)
   - `logs` — searchable log store
   - `pager` — paging + incident history
   - `code` — repo host: PRs, diffs, CODEOWNERS, deploy history
   - `alert-channels` — Slack channels where alerts and incident chatter land
   - `incidents` — where incident records live: threads in the on-call
     channel (the zero-infrastructure default), per-incident channels if
     the team's incident tooling provisions them, pager incident objects,
     or tickets. Ask the human how an incident is *declared* today and bind
     to that — never invent a new incident process during setup.
   - `deploys` — deploy/release feed, if separate from `code`
4. Write `STACK.md` from `templates/STACK.md`: one line per capability →
   concrete connection, plus the probe result and any gaps ("no pager
   connected — paging phase of routines will be skipped").
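
One way steps 2 through 4 could fit together, as a sketch. `Probe`, the result
labels, and the connection names are hypothetical; the line layout follows the
table in `templates/STACK.md`, which defines the real format.

```python
from dataclasses import dataclass

SLOTS = (
    "metrics", "logs", "pager", "code",
    "alert-channels", "incidents", "deploys",
)


@dataclass
class Probe:  # hypothetical record of one read-only probe
    slot: str
    connection: str
    result: str  # assumed labels: "ok", "403", "missing"


def capability_map(probes: list[Probe]) -> tuple[list[str], list[str]]:
    """Return one line per capability, plus slots with no working binding."""
    lines, gaps = [], []
    for slot in SLOTS:
        found = [p for p in probes if p.slot == slot]
        if not found and slot == "deploys":
            # No separate deploy feed: reuse the repo host's deploy history.
            found = [p for p in probes if p.slot == "code"]
        bound = ", ".join(p.connection for p in found)
        results = ", ".join(p.result for p in found)
        # Template columns: Capability | Bound to | Probe result | Notes.
        lines.append(
            f"| `{slot}` | {bound or 'nothing connected'} | {results} | |"
        )
        if not any(p.result == "ok" for p in found):
            gaps.append(slot)
    return lines, gaps


# Hypothetical connection names.
lines, gaps = capability_map([
    Probe("metrics", "dashboards-mcp", "ok"),
    Probe("logs", "log-store-mcp", "403"),
    Probe("code", "repo-host", "ok"),
])
```

A connection that exists but refuses access is still a gap, so it appears
both on its line and in the gap list.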

**Gate:** post the capability map. Ask the human, explicitly and numbered:
(1) confirm or correct each binding; (2) name any alert channels you
couldn't discover; (3) how is an incident DECLARED on this team today —
thread convention, per-incident channel, pager object, ticket? (This
question is mandatory even if the `incidents` bullet was answered — a
guessed declaration convention poisons everything downstream.) Do not
proceed.

## Phase 1 — Mine

Goal: draft the triage playbooks from the team's own history instead of a
blank page.

0. **Agree the scope before reading anything.** The window question is also
   the consent question — ask it in one message that names exactly what
   you'll read:

   > I'll mine resolved incidents to draft your playbooks. That means
   > reading, over the window you pick: your pager's incident history, the
   > incident threads and alert traffic in {{the bound channels, named}},
   > and any postmortem docs you point me at. I extract investigation
   > steps and root causes — symptoms, queries, fixes. I won't quote
   > individuals or read channels beyond those named. How far back — 30,
   > 60, or 90 days? And is there anything to exclude (a channel, a
   > specific incident, a time range)?

   Honor exclusions absolutely, and if history retrieval comes up short of
   the agreed window (search depth, retention), say what you actually
   covered — never silently mine less than agreed.

1. **Collect.** Pull the resolved incidents from the agreed sources only, and
   set aside the Phase 3 holdouts before mining the rest. For each mined
   incident, record the triggering alert, the thread, who responded, what
   they checked (queries, dashboards, commands visible in the thread), the
   stated root cause, the fix, and the time to resolution.
2. **Cluster into failure classes.** Aim for 3–7 classes that cover ≥80% of
   incidents; everything else goes in an `uncategorized` list, not a forced
   class. Name classes by symptom, not by root cause ("merge queue stalled",
   not "the Redis bug").
3. **Draft one reference file per class** using the structure in
   `skills/triage/references/test-failures.md` (the worked example):
   symptoms, first checks (the queries humans actually ran, generalized),
   a correlation table of "if you see X and Y, it means Z" mined from the
   resolutions, known-cause pointers into `lessons.md`, and escalation hints.
   **Every mined row carries provenance:** `(seen 3×: INC-nnn, INC-nnn,
   INC-nnn)` or `(seen 1×, unverified)`.
4. **Seed `lessons.md`** from `templates/lessons.md`: one entry per distinct
   resolved incident, in the entry formats defined there (incident /
   investigation / GOTCHA), newest first, and write its opening Status
   banner.
5. **Propose the routing tree** for `ONCALL.md`: cross CODEOWNERS (or module
   ownership) with who actually responded per class in the threads. Where
   they disagree, flag it — that's a question for Phase 2, not a guess.
   While you're in the data, check concentration: if one person handled
   most incidents across classes, flag it as a **bus-factor finding** for
   the Interview — framed as team resilience ("routing currently depends
   heavily on one responder; do you want the tree to distribute this?"),
   never as commentary on the person. Do not route around it yourself.

6. **Draft the alert-coverage report.** The mined incidents also grade the
   team's alerting. Look for three signatures and propose accordingly,
   every item with provenance:
   - **Coverage gaps** — incidents a *human* noticed with no alert firing:
     propose a new rule ("would have caught INC-311, INC-322").
   - **Late alerts** — alert fired long after observable onset: propose a
     tightened threshold/window, with the onset evidence.
   - **Noise** — rules that fired repeatedly with no incident: propose
     retirement or a raised threshold.
   Write the report to `alert-coverage.md` at the repo root (it lives
   there permanently — later post-incident proposals and decisions append
   to it, so declined proposals aren't re-proposed). Proposals are drafts
   for humans to review at the gate; none is installed in this phase.
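
The mechanical parts of steps 2, 3, and 6 can be sketched as follows. The
`Incident` fields, function names, rule names, and the `INC-9xx` IDs are
hypothetical. What counts as "late" or "repeatedly" is an assumption, so both
cutoffs are required arguments with no defaults.

```python
from collections import Counter
from dataclasses import dataclass
from typing import Optional


@dataclass
class Incident:  # hypothetical shape of one mined incident
    id: str
    failure_class: str        # "uncategorized" when no class fits
    onset_min: int            # first observable symptom, in minutes
    alert_min: Optional[int]  # None means a human noticed, no alert fired
    rule: Optional[str]       # rule that fired, if any


def provenance(ids: list[str]) -> str:
    """Build the tag every mined row carries."""
    if not ids:
        raise ValueError("a mined row needs at least one incident")
    if len(ids) == 1:
        return "(seen 1×, unverified)"
    return f"(seen {len(ids)}×: {', '.join(ids)})"


def clustering_ok(incidents: list[Incident]) -> bool:
    """True when 3 to 7 classes cover at least 80% of incidents."""
    classes = {i.failure_class for i in incidents} - {"uncategorized"}
    covered = sum(i.failure_class != "uncategorized" for i in incidents)
    return 3 <= len(classes) <= 7 and covered * 100 >= 80 * len(incidents)


def alert_coverage(
    incidents: list[Incident],
    firings: list[str],
    late_after_min: int,  # assumed cutoff, reviewed by a human
    noisy_after: int,     # assumed cutoff, reviewed by a human
) -> dict[str, list[str]]:
    """Sort history into the three signatures: gaps, late alerts, noise."""
    useful = {i.rule for i in incidents if i.rule}
    return {
        "gaps": [i.id for i in incidents if i.alert_min is None],
        "late": [
            i.id
            for i in incidents
            if i.alert_min is not None
            and i.alert_min - i.onset_min > late_after_min
        ],
        "noise": sorted(
            rule
            for rule, count in Counter(firings).items()
            if count >= noisy_after and rule not in useful
        ),
    }


# Hypothetical history.
history = [
    Incident("INC-311", "merge queue stalled", 0, None, None),
    Incident("INC-322", "merge queue stalled", 0, None, None),
    Incident("INC-901", "test failures", 0, 45, "flake-rate"),
    Incident("INC-902", "deploy stuck", 0, 2, "deploy-age"),
    Incident("INC-903", "uncategorized", 0, 1, "deploy-age"),
]
report = alert_coverage(history, ["cpu-blip"] * 6 + ["flake-rate"] * 6, 15, 5)
```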

**Gate:** the gate post MUST open with a verifiable header. These are
mechanical self-checks, not prose:

- (a) The mined incident-ID list, checked three ways: its count equals the
  `lessons.md` entry count, it contains zero holdout IDs, and it contains
  zero excluded IDs. State all three checks and their results.
- (b) A line reading exactly "Routing conflicts: none" or "Routing
  conflicts: [list]". Resolving a conflict silently is forbidden, and this
  line makes silence impossible.
- (c) One sample correlation row showing its provenance tag.
- (d) A standalone checklist of EVERY routing-tree handle and every
  correlation-row action target (who gets @-mentioned or paged, ever), each
  on its own line for individual confirmation. These are the rows a poisoned
  or mistaken mining pass would weaponize, so they get eyes one by one, not
  a skim inside 40 drafts.

Then post a summary table (class → incident count → confidence) and the
draft files. Every draft is reviewable markdown; ask the human to correct,
delete, or confirm each class. Low-confidence rows stay marked even after
this gate; only repeated confirmation in production removes the annotation.
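
A sketch of how that header could be assembled so that none of (a) through
(d) can be skipped. `gate_header`, the PASS/FAIL wording, the conflict
separator, and the sample handles and IDs are assumptions.

```python
def gate_header(
    mined: set[str],
    lessons_entries: int,
    holdouts: set[str],
    excluded: set[str],
    conflicts: list[str],
    sample_row: str,
    targets: list[str],
) -> list[str]:
    """Hypothetical helper: build the Phase 1 gate header, line by line."""
    if "(seen " not in sample_row:
        raise ValueError("the sample row must show its provenance tag")
    # (a) All three checks are reported, whether they pass or fail.
    checks = [
        (len(mined) == lessons_entries,
         f"{len(mined)} mined IDs, {lessons_entries} lessons.md entries"),
        (not mined & holdouts, f"holdout IDs mined: {len(mined & holdouts)}"),
        (not mined & excluded, f"excluded IDs mined: {len(mined & excluded)}"),
    ]
    # Assumed wording for the result prefix.
    header = [f"{'PASS' if ok else 'FAIL'}: {text}" for ok, text in checks]
    # (b) The line is emitted even when there is nothing to list.
    header.append("Routing conflicts: " + ("; ".join(conflicts) or "none"))
    # (c) One sample row, then (d) one checkbox per distinct target.
    header.append(sample_row)
    header.extend(f"- [ ] {target}" for target in sorted(set(targets)))
    return header


# Hypothetical IDs and handles.
header = gate_header(
    mined={"INC-311", "INC-322"},
    lessons_entries=2,
    holdouts={"INC-900"},
    excluded=set(),
    conflicts=[],
    sample_row="X and Y means Z (seen 2×: INC-311, INC-322)",
    targets=["@team-b", "@team-a", "@team-a"],
)
```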

## Phase 2 — Interview

Goal: fill the policy blanks that cannot be mined. Ask **only** these, one
block at a time, offering mined suggestions where you have them:

1. **Paging criteria.** For each metric worth paging on: threshold, sustain
   window, and exemptions (deploy windows, known-noisy periods). Suggest
   values from alert history ("this metric's alerts self-resolved under 4%
   in 11 of 12 cases — suggest paging at sustained >4%/10min") but the human
   sets the number (rule 15).
2. **Severity norms.** What's a page vs. a business-hours ping vs. a morning
   log line.
3. **Escalation owners.** Resolve every routing-tree conflict flagged in
   Phase 1; get the real group handles (route to groups, not individuals).
   If Phase 1 flagged a bus-factor finding, raise it here as a resilience
   question and let the team decide whether the tree should distribute
   load differently than history did.
4. **Deploy windows.** How to tell a deploy is in progress (the `deploys`
   capability, a channel, a calendar).
5. **Escalation timeout and fallback alerting.** Two decisions, both the
   human's:
   - *Timeout:* when Claude posts a page-severity finding and @-mentions
     the routed owner, how long does it wait for acknowledgment before
     escalating — and to whom? An ack is an **explicit affirmative from a
     human** ("ack", "on it", or the team's designated reaction, from a
     person) — bot posts, alert traffic, and passive emoji do not count.
     Suggest a default ({{15 min}} → the escalation handle from block 3),
     but the human sets both the clock and the ladder. Also ask for the
     **terminal step**: if the escalation itself goes unacked, what
     happens — repeat-page via the pager's escalation policy, a wider
     channel post, or an explicitly accepted "unattended until morning"
     posture? The ladder must end somewhere deliberate. Without answers,
     Claude never re-pings on its own.
   - *Fallback:* when a page-severity finding can't page (no `pager`
     bound in `STACK.md`, or the page call fails), what happens instead?
     Offer the options and let them choose: @-mention the escalation
     group in the on-call channel; post to a designated always-watched
     channel; or hold for the morning log (only sane for teams with no
     off-hours expectations — say so). Be honest about the first two:
     **Slack @-mentions don't penetrate Do-Not-Disturb**, so an
     @-mention fallback is business-hours-grade coverage — tell the team
     this before they choose it. Record the choice in `ONCALL.md`;
     never invent a fallback mid-incident.

6. **Alert-rule proposals: format and install mode.** Two decisions:
   - *Format:* which alerting tool should proposals target, and in what
     paste-ready native form (monitor JSON, Terraform, PromQL, UI steps)?
     Prose proposals are not acceptable output — a proposal is something a
     human can install in under a minute.
   - *Install mode:* **default — Claude drafts, a human installs** (the
     paste is the permission; keeps the kit fully read-only). Or the
     **alert-editor extension**, opt-in only: a separate write credential
     to the alerting tool, additive-only — Claude may CREATE a new rule
     after explicit per-rule approval in the channel, may never modify,
     delete, or silence an existing rule, and logs every write to
     `lessons.md`. If they opt in, record it in `ONCALL.md` and
     `STACK.md`'s access posture. Present the trade honestly: the
     extension saves a paste; the default keeps "no write credentials to
     monitored systems" true without asterisks.

7. **Confirm the read-only guarantee.** Not a question — a statement to
   make once, so the team knows the contract: this agent never changes the
   state of any monitored system; its only outputs are messages, log
   entries, proposed PRs, and pages. There is no allowlist to configure.
   Teams that want automated mitigation are outside this kit's scope and
   should design that separately, on an accountable human identity.

8. **Lifecycle windows and standing reports.** Three decisions, all
   human-set numbers (rule 15):
   - *Staleness/zombie windows:* how long an open incident stays quiet
     before a "looks stale" nudge ({{24h}} suggested) and before the
     handoff's zombie list ({{72h}} suggested) — these gate what Claude
     *says*, never what it changes.
   - *Morning sitrep:* on or off, what time, and confirm the "post
     nothing when empty" behavior.
   - *Weather report:* opt in or skip — show the cost anchor from
     `templates/routines.md` and the cadence-guard design before they
     choose. Skipping is the default and completely fine (status stays
     on-demand). If they opt in, three things go into `ONCALL.md`: the
     cadence targets, the report-page binding, and the mood
     tier-boundary table (the two base signals and the human-set
     boundaries mapping each to sunny/partly_cloudy/overcast/stormy —
     the weather skill refuses to run without it).
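
To make the answers to blocks 1 and 5 concrete, here is a minimal sketch of a
sustained-threshold check and an escalation ladder. All names, the
one-sample-per-minute input, the exact-match ack test, the handle, and the
30-minute terminal step are assumptions; every number comes from the human.

```python
from dataclasses import dataclass

# Assumption: the team's designated reaction would be added to this set.
ACK_TOKENS = {"ack", "on it"}


def should_page(
    samples: list[float], threshold: float, sustain_min: int, exempt: set[int]
) -> bool:
    """True if the metric stays above threshold for the whole window.

    Assumes one sample per minute; an exempt minute resets the streak.
    """
    streak = 0
    for minute, value in enumerate(samples):
        breaching = value > threshold and minute not in exempt
        streak = streak + 1 if breaching else 0
        if streak >= sustain_min:
            return True
    return False


@dataclass
class Event:  # hypothetical: a reply or reaction on the finding
    minute: int
    from_human: bool
    text: str


@dataclass
class Step:  # hypothetical: one rung of the ladder
    after_min: int
    action: str


def fired_steps(events: list[Event], ladder: list[Step], now: int) -> list[str]:
    """List the rungs that came due before the first human ack."""
    first_ack = min(
        (
            e.minute
            for e in events
            if e.from_human
            and e.minute <= now
            and e.text.strip().lower() in ACK_TOKENS
        ),
        default=None,
    )
    return [
        step.action
        for step in ladder
        if step.after_min <= now
        and (first_ack is None or step.after_min < first_ack)
    ]


# Hypothetical ladder and thread: the bot's "ack" does not stop the clock.
ladder = [Step(15, "mention @escalation-group"), Step(30, "repeat-page")]
events = [Event(3, False, "ack"), Event(20, True, "On it")]
```

An empty ladder fires nothing, which matches the rule that Claude never
re-pings without answers.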

Write the answers into `ONCALL.md` from `templates/ONCALL.md`, replacing
every `{{...}}`. For template fields no block covered (e.g. handoff cadence,
status-on-demand signals), fill in a sensible default, mark each
`(proposed)`, and list them explicitly at the gate for confirmation. Never
leave blanks, and never present a default as the user's decision.

**Gate:** post the completed `ONCALL.md` diff. The human signs off the
policy. Do not proceed.

## Phase 3 — Validate

Goal: prove the drafted playbooks against incidents they weren't built from.

1. Hold out 5–10 resolved incidents **not used** in Phase 1 (or the most
   recent ones if history is thin — say so). Span the failure classes and
   include page-severity incidents where they exist; if none exist, the
   results file states the paging dimension is untested.
2. For each: take only the triggering alert/first message, run the `triage`
   skill as if live (read-only), and produce the diagnosis you would have
   posted. For long-running holdouts, also produce the >30-min update —
   graded against triage step 6a's story-so-far spec, not just the
   diagnosis.
3. Grade **in a fresh context** (a separate session/subagent that didn't
   produce the diagnoses, prompted skeptically; human confirms), per
   `eval/replay.md`: ✅ correct / ⚠️ partially correct / ❌ wrong /
   🚫 harmful (would have misdirected mitigation or paged wrongly).
4. Write `eval/replay-results.md`: the table, per-incident links, and for
   every ❌/🚫 the playbook change that would have prevented it, as a
   proposed diff.
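
One possible way to do step 1's selection is a round-robin across failure
classes with page-severity incidents first. The round-robin itself,
`Candidate`, `pick_holdouts`, and the sample IDs are assumptions, not a
prescribed method.

```python
from collections import defaultdict
from dataclasses import dataclass
from itertools import zip_longest


@dataclass
class Candidate:  # hypothetical resolved incident
    id: str
    failure_class: str
    paged: bool


def pick_holdouts(
    candidates: list[Candidate], mined: set[str], size: int
) -> tuple[list[str], bool]:
    """Return holdout IDs and whether the paging dimension gets tested."""
    if not 5 <= size <= 10:
        raise ValueError("hold out 5 to 10 incidents")
    by_class = defaultdict(list)
    for candidate in candidates:
        if candidate.id not in mined:  # never reuse a Phase 1 incident
            by_class[candidate.failure_class].append(candidate)
    for group in by_class.values():
        group.sort(key=lambda c: not c.paged)  # paged incidents first
    groups = sorted(by_class.values(), key=lambda g: not g[0].paged)
    # Assumed strategy: take one incident per class per round.
    picked = [
        c for row in zip_longest(*groups) for c in row if c is not None
    ][:size]
    return [c.id for c in picked], any(c.paged for c in picked)


# Hypothetical pool; "m1" was already mined.
pool = [
    Candidate("h1", "merge queue stalled", False),
    Candidate("h2", "merge queue stalled", True),
    Candidate("h3", "test failures", False),
    Candidate("h4", "test failures", False),
    Candidate("h5", "deploy stuck", False),
    Candidate("h6", "deploy stuck", False),
    Candidate("m1", "deploy stuck", True),
]
holdouts, paging_tested = pick_holdouts(pool, {"m1"}, 5)
```

When `paging_tested` is false, the results file says so.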

**Gate:** pass = ≥70% ✅+⚠️ **and zero 🚫**. Present the percentage as a
smoke test, not statistics — with 5–10 holdouts one grade swings ~14
points. The real content of this gate is the per-incident review of every
❌/🚫 and its proposed diff; the real quantitative gate is the shadow
period, where evidence actually accumulates. On pass, ask to
proceed. On fail, apply the proposed playbook diffs (with human review)
and re-run with fresh holdouts; a thin-history team that exhausts its
holdouts goes to shadow with the alert-watch routine in review-only mode
rather than re-testing on incidents the playbooks have now seen. Never
lower the bar.
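
The pass rule is small enough to sketch directly. The grade strings stand in
for ✅/⚠️/❌/🚫, and they and `replay_gate` are assumed names.

```python
from collections import Counter

GRADES = {"correct", "partial", "wrong", "harmful"}  # assumed labels


def replay_gate(grades: list[str]) -> tuple[bool, float]:
    """Return (passed, points that a single grade is worth)."""
    if not grades or set(grades) - GRADES:
        raise ValueError("need at least one grade, all from GRADES")
    counts = Counter(grades)
    acceptable = counts["correct"] + counts["partial"]
    # Integer comparison avoids float rounding right at the 70% boundary.
    passed = acceptable * 100 >= 70 * len(grades) and counts["harmful"] == 0
    return passed, 100 / len(grades)
```

A single harmful grade fails the gate however good the rest are, and each
grade is worth 100/n points (about 14 at seven holdouts).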

## Phase 4 — Install

Goal: turn it on, narrowest first.

0. **Verify channel connectivity before anything else.** This phase only
   works from the Slack channel. The checklist, done by the human:
   `/invite @Claude` to the on-call channel and each alert channel to be
   watched; an Owner adds this repo to the channel's access bundle. Then
   the proof: **from the channel**, ask `@Claude what can you access from
   this channel?` and have it read `ONCALL.md` back. If it can't read the
   repo, stop — pasting routines against a repo the channel can't reach
   fails silently. Clear the "channel connectivity: unverified" gap in
   `STACK.md` once this passes.

1. Generate the routine messages from `templates/routines.md`, with real
   channel names, cadences, and `STACK.md` bindings filled in. Order:
   handoff (read-only) → morning sitrep (read-only, if chosen) → alert
   investigation (the alert-watch routine; posts diagnoses) → weather
   (opt-in, event-gated, if chosen in Interview block 8). There is no
   detection routine to install: detection stays in the team's
   deterministic alerting. If a service is launching without alerts,
   propose starter rules per `templates/routines.md` instead.
2. Recommend the shadow period for the alert-watch routine (the handoff is
   a read-only weekly report and goes live immediately). Shadow exits on
   **evidence, not the calendar**: diagnoses post to a review
   channel/thread and are graded daily, and promotion to live follows the
   shadow-exit bar in `eval/replay.md` — the canonical source, which also
   covers the quiet-channel case (too few alerts means extend, not
   promote).
2a. **Create the routine registry.** After the pastes, create (or update) a
   channel canvas — or a pinned message where canvases aren't available —
   titled "Standing work in this channel": every routine's name, schedule,
   one-line purpose, live-or-shadow status, and last-changed date, plus
   one closing line ("to change when/where, edit the routine here; to
   change how/policy, PR {{repo}}"). Humans install routines; you keep
   this registry current whenever standing work changes, so what's
   running is legible at a glance to anyone who joins the channel.
3. The human pastes each routine into the channel (routines belong to the
   channel and its members — you don't install standing work for a team
   without them seeing exactly what it says).
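
The install order and the routine registry can be sketched together. The
function names, the row layout, and the sample row are hypothetical, and
starting the sitrep and weather routines as live is an assumption. Nothing
here installs a routine; it only produces text.

```python
from dataclasses import dataclass
from datetime import date

ORDER = ("handoff", "morning sitrep", "alert investigation", "weather")
OPT_IN = {"morning sitrep", "weather"}


def install_plan(chosen: set[str]) -> list[tuple[str, str]]:
    """Return (routine, starting status) pairs, narrowest first."""
    return [
        # Assumption: only alert investigation starts in shadow.
        (name, "shadow" if name == "alert investigation" else "live")
        for name in ORDER
        if name not in OPT_IN or name in chosen
    ]


@dataclass
class Routine:  # hypothetical record of a routine a human pasted
    name: str
    schedule: str
    purpose: str
    status: str
    changed: date


def registry(routines: list[Routine], repo: str) -> str:
    """Render the registry text; the pipe-separated layout is assumed."""
    rows = [
        f"- {r.name} | {r.schedule} | {r.purpose} | {r.status} | {r.changed}"
        for r in routines
    ]
    closing = (
        "to change when/where, edit the routine here; "
        f"to change how/policy, PR {repo}"
    )
    return "\n".join(["Standing work in this channel", *rows, closing])


# Hypothetical row and repo name.
canvas = registry(
    [Routine("handoff", "weekly", "read-only report", "live", date(2026, 1, 5))],
    "example/oncall",
)
```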

**Gate (final):** confirm each routine the human installed by listing the
channel's standing work back. Remind them: to change *when/where*, edit the
routine in-channel; to change *how/policy*, PR the repo. Setup complete.
